# The oncall charts

Fixed shapes for the three figures oncall work keeps needing:

- a **time chart**: where the wall-clock time of one thing with an id went, with a stalled /
  slowed-down / just-long verdict;
- a **volume graph**: one metric over time as a rate, with the incident window and threshold
  marked;
- an **ingress/egress graph**: traffic in vs out per boundary, with a source→destination
  breakdown of the change.

Chart shapes only; the data comes from whatever this session can read.

A chart in an incident thread is evidence, not decoration. This file fixes the shape of three
pictures so every incident gets the same readable ones. The built-in `dataviz` skill still
governs form and colour for ordinary charts; for the three shapes here, this file wins where the
two differ. The loading skill's rules (`incident-investigate`'s "Only what's important" test,
figures in their own messages, "How to actually make one") still decide whether, where and how a
figure posts.

Render everything yourself: fetch the data with whatever tools this session holds, draw with a
plotting library such as matplotlib, save a PNG, and upload the file. Send several images in a
single file-upload call, never one call per image, and never paste chart source (Slack renders
none of it).

## Rules for every chart

- Save at 200 dpi or more; the common 100 dpi default is blurry in Slack.
- Label series at their line ends, not in a legend; an on-chart legend appears only where a spec
  below says so.
- Write a one-line caption whose **first part is the takeaway**, followed by the time window and
  source. Every number in a caption also appears in the message text, so text and charts never
  disagree.
- Title in plain words naming the finding, never the metric id, and put the date in the title;
  use absolute times on the axis and one named timezone throughout.
- Grey for normal; colour only on problems, one distinct hue per problem kind (never shades of
  one hue), at most three hues.
- Open the saved PNG and look at it before posting: nothing clipped, no overlapping labels, the
  takeaway visible at Slack preview size.
- Save the data tables and the render script beside the PNG (a scratch directory is fine), so
  "re-render to now" later in the incident is cheap.

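Two of these rules, the colour budget and the caption/message agreement, can be checked
mechanically. A minimal sketch, assuming the hex values, the helper names (`palette`,
`numbers_missing_from_message`) and the number-matching regex, none of which this file fixes:

```python
import re

NORMAL = "#9e9e9e"  # assumed grey for normal work
# Assumed hues: vermillion, blue, purple. Three distinct hues, not shades of one.
PROBLEM_HUES = ("#d55e00", "#0072b2", "#cc79a7")

# Assumed pattern: integers, decimals, thousands separators and clock times such as 14:05.
NUMBER = re.compile(r"\d+(?:[.,:]\d+)*")


def palette(problem_kinds):
    """Hypothetical helper: map each problem kind to its own hue, refusing a fourth kind."""
    kinds = list(dict.fromkeys(problem_kinds))  # de-duplicate, keep first-seen order
    if len(kinds) > len(PROBLEM_HUES):
        raise ValueError(f"{len(kinds)} problem kinds; merge or drop down to three")
    return dict(zip(kinds, PROBLEM_HUES))


def numbers_missing_from_message(caption, message):
    """Hypothetical helper: caption numbers that the message text never states."""
    in_message = set(NUMBER.findall(message))
    return [n for n in NUMBER.findall(caption) if n not in in_message]
```

The match is textual, so "41" in a caption and "41.2" in the message count as a disagreement,
which is the strict reading of the rule.
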
## Time chart — where the wall-clock of one thing went

For one subject with an id and a timeline: a job, a build, a deploy, a stuck pipeline, a single
slow request. The answer is a verdict plus three kinds of chart (overview, zooms, breakdown).

**Lanes first.** Split the subject into the layer roles it actually has, outermost first:
caller · scheduler or control plane · worker · child tasks · deliberate waits and retries ·
external dependencies. Name each lane in the subject's own vocabulary and drop roles it does not
have; never draw an empty lane. Build one timeline per lane from that layer's own primary
source, say which sources you used, and cross-check adjacent lanes: an outer interval must
bracket the inner work it caused.
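
The bracketing cross-check can be sketched as follows, assuming each inner interval has already
been paired with the outer interval that caused it. The `Interval` record, the function name and
the one-second clock-skew allowance are illustrative assumptions.

```python
from dataclasses import dataclass
from datetime import datetime, timedelta


@dataclass(frozen=True)
class Interval:
    """Hypothetical record: one span taken from a lane's own primary source."""
    lane: str
    name: str
    start: datetime
    end: datetime


def bracket_violations(pairs, skew=timedelta(seconds=1)):
    """Return the (outer, inner) pairs whose inner work spills outside the outer interval.

    `skew` is an assumed allowance for clock drift between the two sources.
    """
    return [
        (outer, inner)
        for outer, inner in pairs
        if inner.start < outer.start - skew or inner.end > outer.end + skew
    ]
```

A non-empty result is a reason to recheck the sources (clock offsets, mixed timezones, a wrongly
paired parent) before drawing anything.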

**Verdict, null hypothesis first.** Before any chart, say whether anything is actually stuck,
and as of when. Then put every interval of the window into exactly one bucket:

- working
- waiting on its own child tasks
- start-up (submission until the first visible work; always state this number)
- deliberate waits (sleeps, backoff)
- waiting on infra
- blocked on a person (an approval gate, requested input; state it even at zero)
- stuck or retrying without progress
- unaccounted

"Stuck" needs a stated threshold: no progress in the layer's own source for far longer than its
typical step. For the largest bucket and for every problem, name the mechanism in that layer's
own units (requests/s or ms per request for service time, bytes for a download or clone,
attempts × timeout for a retry loop). For an infra-attributed problem, say whether it is specific
to this subject or fleet-wide, with at least one comparison sample.
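
One way to make the "stuck" threshold explicit, as a sketch: take the median spacing between
progress events as the typical step and call anything past a multiple of it a stall. The median,
the factor of 10 and the name `find_stalls` are assumptions; the spec only requires that the
threshold be stated.

```python
from statistics import median


def find_stalls(progress_times, as_of, factor=10):
    """Hypothetical helper: return (threshold, stalls) from progress timestamps in seconds.

    Assumption: "far longer than its typical step" means `factor` times the median step.
    """
    times = sorted(progress_times)
    if len(times) < 2:
        raise ValueError("need at least two progress events to estimate a typical step")
    threshold = factor * median(b - a for a, b in zip(times, times[1:]))
    # Append `as_of` so silence since the last event is tested as well.
    points = times + [as_of]
    stalls = [(a, b) for a, b in zip(points, points[1:]) if b - a > threshold]
    return threshold, stalls
```

A stall that ends at `as_of` supports "stuck now"; one that ends earlier supports "stalled, then
recovered"; an empty list leaves the null hypothesis standing.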

**Chart 1 — overview.** One swimlane per lane in the order above, shared absolute-time x-axis,
an "as of" marker at the right edge, an on-chart legend. The caption names the lanes and what
each colour means.
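
A minimal matplotlib sketch of the overview, assuming spans arrive as
`(lane, kind, start, end)` tuples with timezone-aware datetimes and `hues` maps each problem kind
to its colour. The tuple layout, function names, figure size and grey value are assumptions.

```python
from datetime import timezone

NORMAL = "#9e9e9e"  # assumed grey for normal work


def visible_lanes(lane_order, spans):
    """Hypothetical helper: keep the outermost-first order and drop lanes with no spans."""
    present = {lane for lane, _kind, _start, _end in spans}
    return [lane for lane in lane_order if lane in present]


def draw_overview(lane_order, spans, hues, as_of, title, path, tz=timezone.utc):
    """Hypothetical helper: render the swimlane overview to `path`."""
    # Imported here so visible_lanes stays usable without a plotting backend.
    import matplotlib
    matplotlib.use("Agg")  # file output only, no display needed
    import matplotlib.dates as mdates
    import matplotlib.pyplot as plt
    from matplotlib.patches import Patch

    lanes = visible_lanes(lane_order, spans)
    fig, ax = plt.subplots(figsize=(10, 1.5 + 0.6 * len(lanes)))
    for lane, kind, start, end in spans:
        left, right = mdates.date2num(start), mdates.date2num(end)
        # Kinds without a problem hue fall back to grey.
        ax.barh(lanes.index(lane), right - left, left=left, height=0.6,
                color=hues.get(kind, NORMAL))
    ax.set_yticks(range(len(lanes)))
    ax.set_yticklabels(lanes)
    ax.invert_yaxis()  # outermost lane on top

    edge = mdates.date2num(as_of)
    ax.axvline(edge, color="black", linestyle=":")
    ax.annotate(f"as of {as_of.astimezone(tz):%H:%M}", (edge, 1),
                xycoords=("data", "axes fraction"), ha="right", va="bottom")

    # Absolute times in one named timezone.
    ax.xaxis.set_major_locator(mdates.AutoDateLocator(tz=tz))
    ax.xaxis.set_major_formatter(mdates.DateFormatter("%H:%M", tz=tz))
    ax.set_xlabel(f"time ({tz})")
    ax.set_title(title, loc="left", pad=20)

    handles = [Patch(color=NORMAL, label="normal")]
    handles += [Patch(color=hue, label=kind) for kind, hue in hues.items()]
    ax.legend(handles=handles, loc="upper left", bbox_to_anchor=(1.01, 1), frameon=False)
    fig.savefig(path, dpi=200, bbox_inches="tight")
    plt.close(fig)
```

The legend sits beside the axes rather than over them so it cannot cover a lane.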

**Charts 2..N — zooms.** At least the start-up and the single longest interval, at most four,
with the remaining slots going one per problem. Each zoom is one PNG with two panels on a shared
x-axis: the lanes cropped to the range on top, and beneath them a **waterfall of the steps inside
the range**, in the form an APM trace viewer or a browser network panel uses.

- Draw one row per step (a request, a query, a queue wait, a retry attempt), sorted by start
  time. Each row is a bar from start to end, named in the layer's own vocabulary with its
  duration and indented under the outer interval that brackets it.
- Measure gaps along the main chain only, from a step's end to the start of the next step under
  the same parent; parallel steps are drawn as rows but never produce a gap. Label a gap when it
  is the largest in the range or at least 5% of the range.
- Give retry attempts separate rows, up to ~20, so a retry loop reads as a staircase; past that,
  collapse the run into one row labelled "N attempts × T s".
- Draw a problem gap as a hatched span in the problem hue, never a solid bar, so a wait never
  looks like work.
- In each caption, state the zoomed range and name the largest gap on the main chain together
  with what the subject was waiting on during it.
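
The gap and retry rules can be sketched as follows. The `Step` record, its `parallel` flag for
off-chain work, and the function names are assumptions.

```python
from collections import defaultdict
from typing import NamedTuple


class Step(NamedTuple):
    """Hypothetical waterfall row; times are seconds."""
    name: str
    parent: str
    start: float
    end: float
    parallel: bool = False  # assumed flag: drawn as a row, never part of a gap


def labelled_gaps(steps, range_start, range_end, share=0.05):
    """Return (from_step, to_step, seconds) for each main-chain gap that earns a label."""
    chains = defaultdict(list)
    for step in sorted(steps, key=lambda s: s.start):
        if not step.parallel:
            chains[step.parent].append(step)
    gaps = [
        (a.name, b.name, b.start - a.end)
        for chain in chains.values()
        for a, b in zip(chain, chain[1:])
        if b.start > a.end
    ]
    if not gaps:
        return []
    largest = max(seconds for _, _, seconds in gaps)
    cutoff = share * (range_end - range_start)
    return [g for g in gaps if g[2] == largest or g[2] >= cutoff]


def retry_rows(attempts, timeout, limit=20):
    """Keep one row per attempt up to `limit`; beyond it, collapse the run into one row."""
    if len(attempts) <= limit:
        return list(attempts)
    label = f"{len(attempts)} attempts × {timeout:g} s"  # attempts × timeout
    start, end = min(a.start for a in attempts), max(a.end for a in attempts)
    return [Step(label, attempts[0].parent, start, end)]
```

Grouping by `parent` keeps a gap from being measured between steps that belong to different outer
intervals.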

**Last chart — where the time went.** The buckets as one bar that partitions the window (sums to
~100%; draw *unaccounted* rather than hiding it), every segment labelled with its percentage,
0% buckets named in the caption instead of drawn. Parallel work (fan-out child jobs) is a
separate bar underneath, never added into the main one. The caption lists every bucket's share,
and the verdict must be entailed by this breakdown.
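
A minimal sketch of the partition behind that bar, assuming intervals arrive as
`(bucket, start, end)` tuples in seconds with parallel work already set aside. The shortened
bucket keys and the name `breakdown` are illustrative.

```python
# Assumed short keys for the verdict buckets.
BUCKETS = (
    "working", "child tasks", "start-up", "deliberate waits", "infra",
    "blocked on a person", "stuck or retrying", "unaccounted",
)


def breakdown(intervals, window_start, window_end):
    """Hypothetical helper: return (drawn_shares, zero_buckets), shares in percent."""
    totals = dict.fromkeys(BUCKETS, 0.0)
    cursor = window_start
    for bucket, start, end in sorted(intervals, key=lambda item: item[1]):
        # Each moment belongs to exactly one bucket, so overlap or overrun is an error.
        if start < cursor or end > window_end:
            raise ValueError(f"{bucket} [{start}, {end}] overlaps or leaves the window")
        totals["unaccounted"] += start - cursor  # uncovered time before this interval
        totals[bucket] += end - start
        cursor = end
    totals["unaccounted"] += window_end - cursor  # uncovered tail of the window
    span = window_end - window_start
    shares = {bucket: 100 * total / span for bucket, total in totals.items()}
    drawn = {bucket: share for bucket, share in shares.items() if share > 0}
    zero = [bucket for bucket, share in shares.items() if share == 0]
    return drawn, zero
```

Raising on overlap stops fan-out work from leaking into the main bar; `drawn` feeds the segments
and `zero` feeds the caption.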

## Volume graph — did the volume move, and when

For "how big is the incident", "did the fix help", "is traffic back to normal": the one metric
the incident moved, over time.

- Plot it as a **rate** (events/s, or per-bin with the bin-to-day conversion stated once in the
  caption), never a raw cumulative count; start the y-axis at 0 for count-based metrics.
- Mark the incident window: labelled vertical lines at onset and at each mitigation or deploy.
- Give it a comparator: the same weekday of a pre-incident reference week as a dashed grey
  overlay, or a counterfactual band ("what it would have been") where one can be computed. A
  band that cannot be measured gets a conservative floor and an "at least" label, never a point
  estimate dressed as a measurement.
- Draw the threshold as a labelled line in the metric's own unit: the monitor's threshold, or
  the target the team holds the signal to.
- Attribute every percentage to its denominator in the same sentence ("−12% *of what*"), and
  quote absolutes with their load context. Most metrics follow the daily cycle, so the same
  absolute delta at midnight and at peak makes two different claims.
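
The rate, comparator and denominator rules can be sketched as follows, assuming the source
exposes a cumulative counter as `(datetime, count)` samples. The function names, the handling of
counter resets and the sentence template are assumptions.

```python
from datetime import timedelta


def to_rate(samples):
    """Hypothetical helper: turn cumulative (time, count) samples into (time, events/s)."""
    rates = []
    for (t0, c0), (t1, c1) in zip(samples, samples[1:]):
        if c1 >= c0:  # assumption: a drop is a counter reset, so that bin is left out
            rates.append((t1, (c1 - c0) / (t1 - t0).total_seconds()))
    return rates


def overlay_reference(reference, weeks_back):
    """Shift a reference series forward by whole weeks so the weekdays line up."""
    shift = timedelta(weeks=weeks_back)
    return [(t + shift, rate) for t, rate in reference]


def describe_change(current, baseline, baseline_name, unit="events/s"):
    """State the percentage, its denominator and both absolutes in one phrase."""
    pct = 100 * (current - baseline) / baseline
    return f"{pct:+.0f}% of {baseline_name} ({baseline:g} to {current:g} {unit})"
```

If a daylight-saving change falls between the two weeks, shifting UTC timestamps leaves the local
daily cycle offset by that change, which is worth checking before reading the overlay.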

## Ingress/egress graph — what flows in and out

For a traffic, bandwidth, saturation or cost question at a boundary: a region pair, a cluster
edge, a load balancer, a third-party API.

- **In and out on one panel, same units** (bytes/s or requests/s), so asymmetry is visible; one
  panel per boundary when there are several.
- **Break the change down by source→destination pair**: stacked areas over the window, or ranked
  bars for the spike window, sorted so the pair carrying the change leads. Rank pairs by growth
  against a pre-spike baseline, not by absolute size; otherwise the biggest steady flow always
  comes first and says nothing about the change.
- Mark the spike window, and draw the quota or capacity limit as a labelled line where one
  exists; headroom is usually the question being asked.
- The queries come from the responder's own tools (the cloud provider's quota and flow metrics,
  the proxy's byte counters, the balancer's logs); this spec fixes only the picture.
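
A minimal sketch of the ranking and headroom figures, assuming each window is a dict from a
`(source, destination)` pair to its rate samples. Reading "growth" as the rise in mean rate
(rather than a ratio) is an assumption, as are the function names.

```python
from statistics import fmean


def rank_by_growth(baseline, spike):
    """Hypothetical helper: (pair, growth) sorted so the pair carrying the change leads."""
    def mean_rate(window, pair):
        samples = window.get(pair)
        return fmean(samples) if samples else 0.0  # assumption: an absent pair carried nothing

    growth = {
        pair: mean_rate(spike, pair) - mean_rate(baseline, pair)
        for pair in baseline.keys() | spike.keys()
    }
    # Largest rise first; the pair itself breaks ties so the order is stable across re-renders.
    return sorted(growth.items(), key=lambda item: (-item[1], item[0]))


def headroom(limit, total_rates):
    """Capacity left at the peak, in the limit's own unit; negative means over the limit."""
    return limit - max(total_rates)
```

A difference is used here because a ratio would let a tiny flow that doubled outrank the pair
that added most of the traffic.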

## Before posting — adversarial re-derivation

Before anything uploads, re-derive the following from the raw rows, not from the chart:

- every headline number;
- that every coloured interval or gap maps to a stated problem, and every stated problem to a
  coloured interval or gap;
- that the breakdown sums to ~100%;
- that one timezone runs throughout;
- that the caption's takeaway is entailed by what the picture shows.

State that the pass ran in the message, where the skill's format has room for it, never on the
chart itself.
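
The mechanical part of this pass can be sketched as one function, assuming each headline number
has been recomputed from the raw rows and problems are identified by a shared label. The name
`audit`, its arguments and both tolerances are assumptions.

```python
import math


def audit(headlines, coloured, stated, shares, timestamps):
    """Hypothetical helper: return a list of failures; empty means these checks passed.

    headlines:  name -> (quoted, recomputed from raw rows)
    coloured:   problem labels on coloured intervals or gaps
    stated:     problem labels named in the message
    shares:     breakdown percentages
    timestamps: datetimes used on the axes
    """
    failures = []
    for name, (quoted, recomputed) in headlines.items():
        if not math.isclose(quoted, recomputed, rel_tol=0.005):  # assumed rounding allowance
            failures.append(f"{name}: quoted {quoted}, raw rows give {recomputed}")
    # The mapping must hold in both directions.
    failures += [f"coloured but not stated: {p}" for p in sorted(set(coloured) - set(stated))]
    failures += [f"stated but not coloured: {p}" for p in sorted(set(stated) - set(coloured))]
    if abs(sum(shares) - 100) > 1:  # assumed reading of "~100%": within one point
        failures.append(f"breakdown sums to {sum(shares):g}%")
    zones = {str(t.tzinfo) for t in timestamps}
    if len(zones) != 1 or "None" in zones:  # naive datetimes stringify their tzinfo as "None"
        failures.append(f"timezones in use: {sorted(zones)}")
    return failures
```

Whether the picture entails the caption's takeaway is not covered here; that check still means
opening the PNG and reading it.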
